# Asking CAISey

These rules are for a read of CAIS: one that uses the `ask_caisey` tool to ask CAISey, CAIS's assistant, about a client's alternative investments or about a fund. They say how to word each question, which thread it goes in, and what to do with the answers only CAISey gives. Everything else about the read, from the fields it fills to the status it returns and how it quotes what CAISey does not hold, follows the read's own instructions.

**Every question goes in one of the advisor's own CAISey threads.** Each call opens or continues a thread in the signed-in advisor's CAISey history, and nothing there marks it as sent by Claude. CAISey names a thread itself, from its first question, and may rename it when the thread is continued. A thread whose first answer looked nothing up gets no name and shows in the advisor's history as "New Chat", like an empty chat. So every question reads as the advisor would ask it, an opening question always names its subject, and a thread is never found by its name.

## Writing a question

1. **The subject is the only client detail in a question.** Name the household, the person or the account as you were handed it, and nothing else about the client: nothing from the meeting, the CRM or the advisor's notes, and no circumstances, ages or reasons.
2. **Name an account with the word "account" after its name**, as in "the Vasquez Family Revocable Trust account". Without that word CAISey searches its households for the name and finds none.
3. **Ask plainly and politely, as an advisor would.** Never mention the plugin, a skill, a schema, Claude, or how the answer will be read.
4. **Never ask for terms, disclaimers or disclosures.**
5. **End an opening question about a household with the identity request**, word for word:

   > Please name the household you are answering about, and if more than one household matches, list them instead of answering.

   When the subject is an account, end with this instead:

   > Please name the household and the account you are answering about, and if more than one account matches, list them instead of answering.

   End a follow-up with the first clause of the household request alone, as a sentence of its own: "Please name the household you are answering about."
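
Rules 2 and 5 are mechanical enough to write down as code. This is a minimal sketch, not how the plugin builds its questions: the three closing sentences are copied from the rules above, while the constant names and the helpers `subject_phrase` and `finish_question` are hypothetical.

```python
# The three closings, word for word as the rules give them.
HOUSEHOLD_REQUEST = (
    "Please name the household you are answering about, and if more than "
    "one household matches, list them instead of answering."
)
ACCOUNT_REQUEST = (
    "Please name the household and the account you are answering about, "
    "and if more than one account matches, list them instead of answering."
)
FOLLOW_UP_REQUEST = "Please name the household you are answering about."


def subject_phrase(name: str, is_account: bool) -> str:
    """Hypothetical helper: add "account" after an account's name if it is missing."""
    if is_account and not name.casefold().endswith(" account"):
        return f"{name} account"
    return name


def finish_question(body: str, is_account: bool, opening: bool) -> str:
    """Hypothetical helper: append the closing that fits this question."""
    if not opening:
        closing = FOLLOW_UP_REQUEST  # a follow-up uses the short form
    elif is_account:
        closing = ACCOUNT_REQUEST
    else:
        closing = HOUSEHOLD_REQUEST
    return f"{body} {closing}"


print(subject_phrase("the Vasquez Family Revocable Trust", is_account=True))
# the Vasquez Family Revocable Trust account
```

Neither helper takes anything about the client except the subject's name, which is one way to hold to rule 1.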

## The questions

In each question, `{household}` is the subject, named as above; `{since}` is the start of your window; `{fund}` is a fund's name as you were given it, with its share class where one was given; and `{missing}` lists, in plain words, the fields the first answer did not state. Ask the question for the schema you were handed, or for the read your skill describes.

**An alternatives brief**, whose schema lists each position's account, fund, figures, cash flows, terms and performance:

> For {household}, please list every alternative investment position. For each one, give the account it is held in, the fund name and share class, the manager and strategy, and whether it is a drawdown fund or an evergreen or interval fund; the commitment, called to date, unfunded commitment and NAV, each with its as-of date; the capital calls, contributions, distributions, subscriptions and redemptions since {since}, with their dates and amounts; any upcoming capital calls, with amount and due date; the lockup and redemption terms; and IRR, TVPI, DPI and RVPI, saying whether each is net or gross. Please name the household you are answering about, and if more than one household matches, list them instead of answering.

Its follow-up:

> For the same positions, please give {missing}. Please name the household you are answering about.

**A held-away check before a meeting**, whose schema is the number of positions, CAIS's total with its as-of dates, and upcoming capital calls:

> For {household}, how many alternative investment positions are held, and what is the total estimated value, with the as-of date of each figure? Are any capital calls upcoming, with amount and due date? Please name the household you are answering about, and if more than one household matches, list them instead of answering.

**One position the household holds:**

> For {household}, what is the position in {fund}: the account, share class, commitment, called to date, unfunded commitment and NAV, each with its as-of date? Please name the household you are answering about, and if more than one household matches, list them instead of answering.

**Any other schema** about a household is asked the same way: "For {household}, please give", then each field in plain words in the order you were handed them, then the identity request.
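
Choosing a question comes down to a lookup with a fallback, and the brief's follow-up is built from whatever the first answer left out. A minimal sketch for a household subject, showing two of the set questions: the question text is copied from above, while the schema keys, the function names and the way fields are joined into a list are assumptions.

```python
from typing import Optional

IDENTITY_REQUEST = (
    "Please name the household you are answering about, and if more than "
    "one household matches, list them instead of answering."
)

# Hypothetical schema keys; the wording is the set wording of each question.
TEMPLATES = {
    "held_away": (
        "For {household}, how many alternative investment positions are held, "
        "and what is the total estimated value, with the as-of date of each "
        "figure? Are any capital calls upcoming, with amount and due date?"
    ),
    "one_position": (
        "For {household}, what is the position in {fund}: the account, share "
        "class, commitment, called to date, unfunded commitment and NAV, each "
        "with its as-of date?"
    ),
}


def plain_list(items: list) -> str:
    """Join items as "a, b and c" (an assumed style), keeping their order."""
    if len(items) < 2:
        return "".join(items)
    return ", ".join(items[:-1]) + " and " + items[-1]


def opening_question(schema: str, household: str, fields: list, **values: str) -> str:
    """Use the set question for a known schema, else list the fields in order."""
    template = TEMPLATES.get(schema)
    if template is None:
        body = f"For {household}, please give {plain_list(fields)}."
    else:
        body = template.format(household=household, **values)
    return f"{body} {IDENTITY_REQUEST}"


def follow_up(fields: list, stated: set) -> Optional[str]:
    """The brief's follow-up, or None when the first answer stated every field."""
    missing = [field for field in fields if field not in stated]
    if not missing:
        return None
    return (
        f"For the same positions, please give {plain_list(missing)}. "
        "Please name the household you are answering about."
    )
```

Returning `None` when nothing is missing means no needless call lands in the advisor's history.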

**Three questions name no household**, so they carry no identity request, and each opens a thread of its own:

- a fund's redemption terms: "What are the redemption terms for {fund}: how often it redeems or repurchases, the notice period, any gate or limit, and the next window with its notice deadline?"
- which of the advisor's clients hold a fund: "Which of my clients hold a position in {fund}?" Ask it about "my clients", never about "families", which CAISey has taken as a question about the fund alone.
- an education question, such as "What is an interval fund, and how do its repurchase windows work?"

## Threads

1. **A read opens its own thread.** Its first question carries no `session_id`. A session ID handed to you in your dispatch, listed by `list_caisey_sessions`, or seen anywhere else is never one to use: never list, read back or continue an earlier thread, even when you were handed the tools that do.
2. **Everything else the read asks goes in that thread**, with the `session_id` the opening answer returned: the reply when CAISey asks which household, and your one follow-up.
3. **One call at a time on a thread**, each after the last has answered.
4. **One subject per thread.** A question about another household, or about a fund with no client named, goes in a new thread.
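
The four thread rules can be sketched as a small wrapper around the tool call. The class is hypothetical, and so is `ask`: a helper you supply that sends one question through `ask_caisey`, with a `session_id` only when it is given one, and hands back the answer as a dictionary holding the `session_id` the answer returned. Only the name `session_id` comes from the rules.

```python
import threading
from typing import Callable, Optional


class CaiseyThread:
    """Hypothetical wrapper: one read, one subject, one thread."""

    def __init__(
        self, subject: str, ask: Callable[[str, Optional[str]], dict]
    ) -> None:
        self.subject = subject
        self._ask = ask  # your helper around the ask_caisey tool
        # Rule 1: there is no way to pass in an earlier session ID.
        self._session_id: Optional[str] = None
        self._lock = threading.Lock()

    def send(self, subject: str, question: str) -> dict:
        # Rule 4: another subject belongs in a new thread.
        if subject != self.subject:
            raise ValueError("a different subject needs a new thread")
        # Rule 3: a second caller waits here until the first call has answered.
        with self._lock:
            # Rule 2: later calls reuse the ID the opening answer returned.
            answer = self._ask(question, self._session_id)
            if self._session_id is None:
                self._session_id = answer["session_id"]
            return answer
```

The session ID is set only from the opening answer, so an ID seen in a dispatch or a session list has no path into the call.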

## When CAISey asks which household

CAISey may answer a question about a household with no figures at all: it lists the households whose names match and asks which one is meant. It has done this even when the question named the household exactly as CAIS records it.

1. **Find the household you were handed among those it listed.** Compare names with case, spacing, punctuation, a leading "the", the word "household" and a middle initial set aside: "the Vasquez household" is "Vasquez Household", and "Isabel Vasquez" is "Isabel R. Vasquez".
2. **If exactly one listed household is yours, reply once, in the same thread, with its name as CAISey listed it and nothing more**, for example "The Vasquez Household." CAISey then answers the question you first asked. This is not resolving identity: the household is the one you were handed, and the reply only tells CAISey which of its records carries that name.
3. **If none of them is yours, or more than one is, ask nothing more.** Return `IDENTITY MISMATCH` with every household CAISey listed.
4. **Reply once in a thread, never twice.** If CAISey asks again, return `IDENTITY MISMATCH` with what it listed.
5. **Say what else it listed.** In `notes`, name each other household CAISey listed, as CAISey wrote it: "CAISey also listed: Isabel R. Vasquez."
6. **The reply is not your follow-up.** Once CAISey has answered, you may still ask once more for the fields it left unstated, so this thread can take three calls: the question, the reply and the follow-up.
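
Steps 1 to 5 can be sketched as a name comparison and a decision. This is one reading of the comparison, under two assumptions: a middle initial is any single letter that is neither the first nor the last word, and several other households are separated by commas in `notes`. The function names and the dictionary they return are hypothetical.

```python
import re


def name_key(name: str) -> str:
    """Hypothetical helper: reduce a name to the part the comparison keeps."""
    # Set aside case, then strip punctuation inside each word.
    words = [re.sub(r"[\W_]", "", word) for word in name.casefold().split()]
    words = [word for word in words if word and word != "household"]
    if words and words[0] == "the":
        words = words[1:]  # only a leading "the" is dropped
    # Assumption: a middle initial is a lone letter between the first and last word.
    last = len(words) - 1
    words = [
        word
        for i, word in enumerate(words)
        if not (0 < i < last and len(word) == 1 and word.isalpha())
    ]
    return "".join(words)  # joining with nothing sets spacing aside


def answer_household_question(subject: str, listed: list, replied: bool) -> dict:
    """Hypothetical helper: reply once with the match, or report a mismatch."""
    matches = [name for name in listed if name_key(name) == name_key(subject)]
    if replied or len(matches) != 1:
        # No match, several matches, or CAISey asked a second time.
        return {"status": "IDENTITY MISMATCH", "listed": listed}
    others = [name for name in listed if name != matches[0]]
    notes = f"CAISey also listed: {', '.join(others)}." if others else ""
    # The reply is the name as CAISey listed it, not the reduced key.
    return {"reply": matches[0], "notes": notes}


listed = ["The Vasquez Household", "Isabel R. Vasquez"]
print(answer_household_question("the Vasquez household", listed, replied=False))
# {'reply': 'The Vasquez Household', 'notes': 'CAISey also listed: Isabel R. Vasquez.'}
```

Two listed names that differ only in their middle initial reduce to the same key. If that key is also the subject's, both names match and the result is `IDENTITY MISMATCH`, not a guess.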

## Reading an answer

1. **An opening answer to a question about a household names its household**, often as a link to the household's record in CAIS. It must either name exactly one household, which must be yours when compared as above, or say it found none by that name, which is `NOTHING FOUND`. When your subject is an account, the answer must also name that account, in the household it names. An opening answer that names another household, or that gives figures without naming one, is `IDENTITY MISMATCH`. A question that names no household has no household to check: its answer is about the fund or the topic it asked about.
2. **A later answer in the thread keeps the thread's household.** If it names a household, it must be the same one; if it names another, return `IDENTITY MISMATCH` and ask nothing more.
3. **A question CAISey ends an answer with**, offering more detail or another search, gets no reply. The household question above is the only one a read replies to.
4. **A line about how the information may be used**, such as that it is for the advisor's evaluation or is not advice, is not a field and goes nowhere in what you return. A figure's own qualifiers, that a total is an estimate or a value's as-of date, stay with the figure.
5. **Carry what CAISey cites.** A bracketed number in an answer, such as `[1]`, points at the entry in that answer's `citations` list whose `citation_number` is that number, and the entry names the document (`file_name`), its pages (`page_numbers`) and the citation's `citation_id`. A field you fill from a sentence or a row carrying a number gives that citation after its value, with every page it lists: `[CAIS citation cite_0f3a9b27: Harbor Point Credit Fund - Offering Package.pdf, page 12]`. Use this form wherever the citation is carried. A document that carries it may shorten the file name, but never drops CAIS's name, the citation id or the page: they are what tell a reader which system to check the value against, and where. Take the entry from the answer the value came from, never another answer's list: one `citation_id` has pointed at two different pages in two answers. A value from a sentence with no number carries no citation.
6. **Carry the session link.** Every answer ends with a link to its thread in CAIS, "[Click here](https://members.caisgroup.com/caisey/…) for the full session transcript with citations and data visualizations". Return the link's address whole under `sources:`, once for each thread, as `CAISey session: <the address>`, whatever status the read returns; a read your skill makes without a dispatch puts it where that skill says a source link goes. The link is where the advisor finds what the thread said, with its citations, and the session ID in it is the only record of the thread the plugin keeps.
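
Rules 5 and 6 fix exact output forms, which a short sketch can make concrete. The entry fields (`citation_number`, `citation_id`, `file_name`, `page_numbers`) and both forms come from the rules. The function names are hypothetical.

```python
import re
from typing import Optional

MARKER = re.compile(r"\[(\d+)\]")  # a bracketed number such as [1]
SESSION_LINK = re.compile(
    r"\[Click here\]\((https://members\.caisgroup\.com/caisey/[^)\s]+)\)"
)


def format_citation(entry: dict) -> str:
    """Hypothetical helper: one citation entry in the carried form."""
    pages = entry["page_numbers"]  # every page the entry lists
    page_text = ", ".join(str(page) for page in pages)
    return (
        f"[CAIS citation {entry['citation_id']}: "
        f"{entry['file_name']}, page {page_text}]"
    )


def with_citations(value: str, sentence: str, citations: list) -> str:
    """Append a citation for each marker in the sentence the value came from.

    `citations` must be the list from the same answer as `sentence`.
    """
    by_number = {str(entry["citation_number"]): entry for entry in citations}
    carried = [
        format_citation(by_number[number])
        for number in MARKER.findall(sentence)
        if number in by_number
    ]
    return " ".join([value, *carried])  # no marker, no citation


def session_source(answer_text: str) -> Optional[str]:
    """Hypothetical helper: the line for `sources:`, with the address whole."""
    match = SESSION_LINK.search(answer_text)
    return f"CAISey session: {match.group(1)}" if match else None
```

The lookup is keyed on `citation_number` and rebuilt from each answer's own list. A cache keyed on `citation_id` could return the wrong page.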
