# Showing a page CAISey cited

These rules apply when the advisor asks to see the source of something a document cites to CAIS. A read of CAIS never shows a cited page: it carries each citation and the session link into what it returns (`ask-caisey.md`, "Reading an answer"), and the document carries both from there.

1. **Take the two IDs from the document.** The citation ID is in the citation, which reads `[CAIS citation <citation_id>: <document>, page <pages>]`. The session ID is the last part of the session link for the thread that citation came from, `https://members.caisgroup.com/caisey/<session ID>`. Never look for either ID anywhere else: never list, read back or continue the advisor's threads to find one.
2. **Call `render_citation_page` with that `session_id` and `citation_id`.** It asks CAISey nothing and opens no thread. It returns the cited pages as images: a `pages` list, each entry with its `page_num` and an `image_base64` holding a JPEG. A single page has run to about two million characters, more than a client may be able to pass on whole.
3. **If every page came back whole, put each one in front of the advisor.** Show the page, or save it as a `.jpg` file beside the document, named for the document and page, and link to it. Save a page only with a tool that writes the file from the result itself, never by retyping its `image_base64`: a retyped copy comes out corrupt, and a page can run to two million characters. Say which document and page it is.
4. **If not, say so, and give the citation and the session link.** This applies when the result was cut short, CAIS returned an error, or you have no way here to show the page or to save it from the result itself. Say which in one sentence, then give the citation as the document carries it and the session link, where CAIS shows the thread with its citations. Leave no file beside the document that you could not open as the page.
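
Step 1 amounts to reading two strings the document already holds. Here is a minimal sketch. The function names and the sample values are hypothetical; only the two formats and the argument names `session_id` and `citation_id` come from the rules above.

```python
import re
from urllib.parse import urlsplit

# Citation format from step 1.
CITATION = re.compile(
    r"\[CAIS citation (?P<citation_id>.+?): "
    r"(?P<document>.+), page (?P<pages>[^\]]+)\]"
)


def citation_id_from(citation: str) -> str:
    """Hypothetical helper: return the ID inside a CAIS citation."""
    match = CITATION.fullmatch(citation.strip())
    if match is None:
        raise ValueError("not a CAIS citation")
    return match["citation_id"]


def session_id_from(link: str) -> str:
    """Hypothetical helper: return the last part of a session link."""
    parts = urlsplit(link.strip())
    # Link format from step 1: /caisey/<session ID>.
    segments = parts.path.strip("/").split("/")
    if (parts.netloc != "members.caisgroup.com"
            or len(segments) != 2 or segments[0] != "caisey"):
        raise ValueError("not a CAISey session link")
    return segments[1]


def render_arguments(citation: str, link: str) -> dict:
    """Hypothetical helper: build the arguments for render_citation_page."""
    return {
        "session_id": session_id_from(link),
        "citation_id": citation_id_from(citation),
    }


# Hypothetical sample values, not real IDs.
args = render_arguments(
    "[CAIS citation c-1: Example Fund Factsheet, page 3]",
    "https://members.caisgroup.com/caisey/s-9",
)
print(args)  # {'session_id': 's-9', 'citation_id': 'c-1'}
```

Both helpers raise rather than guess when a string does not match, since step 1 allows no other place to look for an ID.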
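
The choice between steps 3 and 4 can be sketched as a check on every page before any file is written. This is a minimal sketch that takes the result from step 2, with its `pages` list, as a dict. The function names, the file-naming scheme and the sample bytes are hypothetical. The test for "whole" is a heuristic chosen here: the text decodes, and the bytes start and end with the JPEG start-of-image and end-of-image markers.

```python
import base64
import re
import tempfile
from pathlib import Path
from typing import List, Optional

SOI, EOI = b"\xff\xd8", b"\xff\xd9"  # JPEG start and end markers


def decode_page(image_base64: str) -> Optional[bytes]:
    """Hypothetical helper: return the JPEG bytes, or None if they look cut short."""
    try:
        data = base64.b64decode(image_base64)
    except ValueError:  # covers binascii.Error, e.g. bad padding
        return None
    # Heuristic: a truncated JPEG usually lacks its end marker.
    return data if data.startswith(SOI) and data.endswith(EOI) else None


def save_pages(result: dict, document: str, folder: Path) -> Optional[List[Path]]:
    """Hypothetical helper: save every page, or return None and save nothing."""
    decoded = [
        (page["page_num"], decode_page(page["image_base64"]))
        for page in result.get("pages", [])
    ]
    if not decoded or any(data is None for _, data in decoded):
        return None  # step 4: give the citation and the session link instead

    # Hypothetical naming scheme: <document-slug>-p<page_num>.jpg
    slug = re.sub(r"[^a-z0-9]+", "-", document.lower()).strip("-")
    paths = []
    for page_num, data in decoded:
        path = folder / f"{slug}-p{page_num}.jpg"
        path.write_bytes(data)  # bytes come from the result, never retyped
        paths.append(path)
    return paths


# Hypothetical stand-in bytes: JPEG markers only, not a viewable image.
whole = base64.b64encode(SOI + bytes(8) + EOI).decode("ascii")
with tempfile.TemporaryDirectory() as tmp:
    saved = save_pages(
        {"pages": [{"page_num": 3, "image_base64": whole}]},
        "Example Fund Factsheet", Path(tmp),
    )
    print([path.name for path in saved])  # ['example-fund-factsheet-p3.jpg']
```

Decoding every page first means one truncated page leaves no files behind. The marker check does not prove a file opens as the page, and it cannot notice an entry missing from `pages` altogether, so open each saved file before linking to it.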
