# Showing a new advisor what CAISey can answer

These rules apply during onboarding, once CAIS is connected, at the point where onboarding shows a new advisor an example of what CAISey, CAIS's assistant, can answer. A read of CAIS never shows this example.

The example is an education question. CAISey answers it from CAIS IQ, CAIS's education content, and it names no client, so it needs no client data.

1. **Ask this question through `ask_caisey`, word for word, with no `session_id`**, so it opens a thread of its own:

   > What is an interval fund, and how do its repurchase windows work?

   The question names no household, so it carries no identity request (`ask-caisey.md`, "The questions"). Ask it once and ask nothing after it, including the follow-up topics CAISey offers.
2. **Say that you asked CAISey, and that the question is now one of the advisor's own threads in their CAISey history**, so they are not surprised to find a thread there that they don't remember opening.
3. **Show the answer in CAISey's words**, without its list of follow-up topics or any line about how the information may be used.
4. **Carry what the answer cites and its session link**, as described in `ask-caisey.md`, "Reading an answer". Keep the answer's bracketed numbers. Under the answer, give each number's citation once, taken from this answer's own `citations` list, in that file's form: `[1] [CAIS citation <citation_id>: <file_name>, page <pages>]`. Then give the session link with its full address, as the place where the advisor can read the thread in CAIS with its sources.
5. **If CAISey says its material doesn't cover the question, there is nothing to show.** CAISey has given that answer in cases where CAIS held no CAIS IQ content.
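
The steps above can be sketched in code to show the order of what the advisor sees. This is a minimal sketch. The helper `render_example`, its arguments `citations_by_number` and `covered`, and the wording of the notice and link lines are all hypothetical. The caller passes in each bracketed number's citation, taken from this answer's own `citations` list, and an `answer` that has already had its follow-up topics and usage line removed. Where `ask-caisey.md` says otherwise, that file governs.

```python
import re

# Step 1: asked through ask_caisey, word for word.
# session_id is left out so the question opens a thread of its own.
QUESTION = "What is an interval fund, and how do its repurchase windows work?"

# Hypothetical wording for step 2.
NOTICE = (
    "I asked CAISey this question. It is now one of your own threads "
    "in your CAISey history."
)


def render_example(answer, citations_by_number, session_link, covered=True):
    """Hypothetical helper: the text to show, or None if there is none.

    answer no longer holds follow-up topics or a usage line.
    citations_by_number maps each bracketed number to the citation_id,
    file_name and pages of its citation.
    """
    # Step 5: `covered` is a hypothetical flag, False when CAISey said
    # its material doesn't cover the question.
    if not covered:
        return None

    # Steps 2 and 3: the notice, then the answer with its brackets intact.
    lines = [NOTICE, "", answer, ""]

    # Step 4: a set drops repeated numbers, so each citation appears once.
    numbers = sorted({int(n) for n in re.findall(r"\[(\d+)\]", answer)})
    for number in numbers:
        cite = citations_by_number[number]
        lines.append(
            f"[{number}] [CAIS citation {cite['citation_id']}: "
            f"{cite['file_name']}, page {cite['pages']}]"
        )

    # The session link goes last, with its address unshortened.
    lines += ["", f"Read the thread in CAIS with its sources: {session_link}"]
    return "\n".join(lines)
```

The citation lines are built from the numbers found in the answer text, so an entry in `citations_by_number` that the answer never cites is left out in this sketch.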
